Claude Academy
Lesson 3 of 4 · AI Fluency for pK-12 Train the Trainer
Deck and facilitator guide
Lesson 3 · 30 min
Welcome
Introduction: From learner to trainer
pK-12 Train the Trainer Kit
How to use the kit
Deck and facilitator guide
Learner workbook
Course complete