Your Train the Trainer kit

Estimated time: ~10 minutes to review

Everything you need to run an AI Fluency session for pK-12 educators, in one place. The kit has three ready-to-use pieces:

  • The deck: the full workshop, slide by slide, ready to project.
  • The facilitator guide: the key points and activity setup for every slide, so you can run the session with confidence.
  • The learner workbook: a hands-on companion to hand to your teachers so they can practice the 4Ds themselves.

How to use the deck and facilitator guide

The deck and facilitator guide live together in the next lesson, “Deck and facilitator guide.” Open it to:

  • Present. Click through the deck with the Back and Next buttons, your arrow keys, or the “Jump to section” menu. You can personalize the “Meet your facilitator” slide, and your changes are saved in your browser.
  • Turn on speaker notes. Toggle the notes on to see the facilitator guide (the key points and activity setup for each slide) right below the slide as you present.
  • Download. Use the Download menu to save the deck and the facilitator guide as a PDF or an HTML file, so you can present offline or print handouts.

How to use the learner workbook

The workbook is in the last lesson. Give it to participants so they can follow along. They can review key points, work through the exercises as they go, and download or print their responses to keep after the session.

Acknowledgments and license

Copyright 2026 Anthropic and the American Federation of Teachers. Based on the AI Fluency Framework developed by Prof. Rick Dakan (Ringling College of Art and Design) and Prof. Joseph Feller (University College Cork). Released under the CC BY-NC-SA 4.0 license.