What you'll learn

Estimated time: ~5 minutes

This short lesson sets you up to facilitate. By the end, you'll:

  • See how this Train the Trainer kit connects to AI Fluency for pK-12 Educators
  • Understand why educator voice belongs at the center of AI decisions
  • Know what's in the kit and how to use it to run your own session

From learner to trainer

If you've completed AI Fluency for pK-12 Educators, you already have the foundation: the 4D Framework, the guardrails, and the judgment to use AI well in your own practice. This course turns that foundation outward. It gives you a ready-to-run deck, a facilitator guide, and grade-band exercises so you can walk a room of your colleagues through the same journey in your own voice.

AI is reshaping education right now, and the decisions being made today will affect classrooms for years. Educators like you have to be in the room when those decisions get made: you're closest to the impact, and no algorithm can replicate the relational, human work at the heart of teaching. That's the "why" behind everything you'll facilitate in this kit.

Haven't taken the main course yet? Start there first; this kit assumes you've already built your own fluency.

What's next

The next lesson, Train the trainer kit, lays out everything included and how to use it: a ready-to-run workshop deck, a facilitator guide with slide-by-slide talking points and timing (built into the deck as speaker notes you can toggle on), and a learner workbook to hand to your teachers.

Acknowledgments and license

Copyright 2026 Anthropic and the American Federation of Teachers. Based on the AI Fluency Framework developed by Prof. Rick Dakan (Ringling College of Art and Design) and Prof. Joseph Feller (University College Cork). Released under the CC BY-NC-SA 4.0 license.