The learner workbook

This workbook is an asset to pass on to your learners. Unlike the deck and facilitator guide, which are for you, it is for the people you train. It turns the workshop into something they do: a warm-up reflection, the core 4D activities, a delegation matrix, and a closing commitment.

How to use it. Try the workbook below yourself first. Then use the buttons at the bottom to download it as an HTML file (a fillable copy you can email or post) or a PDF (a printable version). Each learner's responses stay on their own device.

What's next

That's the full Train the Trainer kit: the deck, the facilitator guide, and the learner workbook. Take them back to your building, adapt them to your room, and lead your colleagues through the 4D Framework in your own voice. Revisit AI Fluency for pK-12 Educators any time to keep deepening your own practice.

Acknowledgments and license

Copyright 2026 Anthropic and the American Federation of Teachers. Based on the AI Fluency Framework developed by Prof. Rick Dakan (Ringling College of Art and Design) and Prof. Joseph Feller (University College Cork). Released under the CC BY-NC-SA 4.0 license.